# Workflows

End-to-end personal Claude Code setups: how one person or one workflow combines `CLAUDE.md`, settings, hooks, skills, subagents and habits to get real work done. Each person or workflow gets its own folder, for example `workflows/<name>/`.

Each entry follows [`_template/README.md`](../../_template/README.md) and should be runnable, or at least reproducible, from its folder alone.
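
One way to start a new entry is to create its folder and seed it with the template. This is a minimal sketch, assuming that a copy of the template README is a reasonable starting point and that the template sits two levels above this directory, as in the link above. The helper `new_workflow` and its parameters are hypothetical, not tooling provided by this repository.

```python
from pathlib import Path


def new_workflow(workflows_dir: Path, name: str) -> Path:
    """Hypothetical helper: create <workflows_dir>/<name>/ with a copy of the template README."""
    workflows_dir = workflows_dir.resolve()
    # Assumption: the template lives at ../../_template/README.md relative to workflows/.
    template = workflows_dir.parent.parent / "_template" / "README.md"
    # Read the template first so a missing file does not leave an empty entry folder behind.
    content = template.read_bytes()
    entry = workflows_dir / name
    # mkdir() raises FileExistsError if the entry already exists, so nothing is overwritten.
    entry.mkdir()
    (entry / "README.md").write_bytes(content)
    return entry
```

Called from this directory, `new_workflow(Path("."), "my-setup")` (a placeholder name) would create `my-setup/README.md` to fill in. The `CLAUDE.md`, settings, hooks, skills and subagents the setup relies on can then be added alongside it so the folder stands alone.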
